# Design and Slides in Claude Desktop
Source: https://claude.com/docs/government/desktop/design-and-slides

Make, find, export, or delete a design or a slide deck in Claude Desktop for Claude for Government, and turn Design and Slides on for your members.

> **Who this is for:** Anyone who uses Claude Desktop in Claude for Government. The last section is for administrators who turn Design and Slides on.

With Design and Slides, you ask Claude for a design or a slide deck. A design can be a mockup, a poster, or a web page, for example. The design or deck opens beside your conversation, and both you and Claude can edit it.

To edit or export a design or deck yourself, you need a mouse or another pointing device. With the keyboard alone, you can ask Claude to create and change one.

> [!NOTE]
>
> Design and Slides are in beta. They are off until [your administrators turn them on](#turn-on-design-and-slides), and they require Claude Desktop 6.6395.0 or later.
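
To check an installed version against this minimum, compare the version parts as numbers rather than as text. Here is a minimal Python sketch, assuming that version strings contain only digits and dots. The helpers `parse_version` and `meets_minimum` are hypothetical and are not part of Claude Desktop.

```python
MIN_VERSION = "6.6395.0"  # minimum version stated in the note


def parse_version(version: str) -> tuple[int, ...]:
    """Hypothetical helper: split a dotted version into integers."""
    # Assumption: the version contains only digits and dots.
    return tuple(int(part) for part in version.split("."))


def meets_minimum(installed: str, minimum: str = MIN_VERSION) -> bool:
    """Hypothetical helper: True if installed is the minimum version or later."""
    # Tuples compare part by part, from left to right.
    return parse_version(installed) >= parse_version(minimum)


print(meets_minimum("19.9903.0"))  # True
print("19.9903.0" >= MIN_VERSION)  # False: as text, "1" sorts before "6"
```

The last line shows why a text comparison misleads: 19.9903.0 is later than 6.6395.0, even though it sorts earlier as text.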

## Start a design or deck

Start from one of these places:

* **The Artifacts page**: click **Artifacts** in the sidebar. Under **Make something new**, click the **Design** or **Slides** card. A blank design or deck opens beside a message box, where you tell Claude what to make.
* **The home screen**: in the message box, type `/design` or `/slides`, then what you want, and send the message.
* **An open chat or task, or a project's page**: in Claude Desktop 7.37095.0 or later, type `/design` or `/slides` in the message box of that chat, task, or page, then what you want, and send the message. To open a project's page, go to **Projects** and click the project's card.

You see the card and the command only for the features, Design or Slides, that your administrators turned on.
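
The starting places depend on both your version and your administrators' settings. The following minimal sketch models those rules, assuming that a version is a tuple of three integers. The function `start_options` and the example version `(7, 0, 0)` are hypothetical and are for illustration only.

```python
# Feature names and their commands, as listed on this page.
COMMANDS = {"Design": "/design", "Slides": "/slides"}


def start_options(
    version: tuple[int, int, int], enabled: set[str]
) -> list[tuple[str, str]]:
    """Hypothetical helper: list (place, what to click or type) pairs."""
    if version < (6, 6395, 0):
        return []  # older than the minimum version for Design and Slides
    options = []
    for kind, command in COMMANDS.items():
        if kind not in enabled:
            continue  # administrators have not turned this feature on
        options.append(("Artifacts page", f"{kind} card"))
        options.append(("home screen", command))
        if version >= (7, 37095, 0):
            options.append(("open chat, task, or project page", command))
    return options


# (7, 0, 0) is a made-up version that falls between the two thresholds.
print(start_options((7, 0, 0), {"Slides"}))
# [('Artifacts page', 'Slides card'), ('home screen', '/slides')]
```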

When Claude asks to create a design or deck, or to save a change to one, click **Create** or **Update**.

To have Claude use your brand's colors and typography, [add a design system on your computer](/docs/third-party/claude-desktop/design-and-slides#add-a-design-system-on-one-computer).

## Find a design or deck again

Click **Artifacts** in the sidebar, then click the design or deck to open it. Designs and decks are stored on your computer, so they are available only on that computer. The zip file that moves your data to another computer [leaves them out](/docs/government/desktop/import#what-the-zip-file-leaves-out), so [export](#export-a-design-or-deck) the ones you want to keep before you move.

With Cowork, the **Artifacts** page also lists your other artifacts, the interactive pages that Claude builds for you.

## Export a design or deck

Open the design or deck and click **Export**. In Claude Desktop versions earlier than 19.9903.0, click the title of the design or deck before you click **Export**. You can export a design as a web page (HTML) or a PDF, and a deck as a web page, a PDF, or a PowerPoint file.
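
The export steps vary by version, and the formats vary by type. This minimal sketch combines both rules. The function `export_steps` and the example version `(19, 0, 0)` are hypothetical.

```python
# Formats available for each type, as listed on this page.
EXPORT_FORMATS = {
    "design": ("HTML", "PDF"),
    "deck": ("HTML", "PDF", "PowerPoint"),
}


def export_steps(kind: str, fmt: str, version: tuple[int, int, int]) -> list[str]:
    """Hypothetical helper: list the clicks needed to export a design or deck."""
    if fmt not in EXPORT_FORMATS[kind]:
        raise ValueError(f"a {kind} cannot be exported as {fmt}")
    steps = [f"open the {kind}"]
    if version < (19, 9903, 0):
        steps.append("click its title")  # needed only in earlier versions
    steps.append("click Export")
    return steps


# (19, 0, 0) is a made-up version earlier than 19.9903.0.
print(export_steps("deck", "PowerPoint", (19, 0, 0)))
# ['open the deck', 'click its title', 'click Export']
```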

## Delete a design or deck

Click **Artifacts** in the sidebar, open the menu on the design or deck, select **Delete**, and confirm.

When you delete the conversation where you made a design or deck, read the confirmation first:

* If it mentions artifacts or is titled **Delete chat**, the designs and decks made in the conversation are deleted too. In Claude Desktop 20.3155.0 or later, the ones that you also changed in another conversation are kept.
* Otherwise, they stay on the **Artifacts** page.
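
These two cases can be sketched as a single check for one design or deck made in the conversation. This is a minimal model of the rules above, not how Claude Desktop implements them. The function `deleted_with_conversation`, its parameters, and the example version `(20, 0, 0)` are hypothetical.

```python
def deleted_with_conversation(
    title: str,
    mentions_artifacts: bool,
    changed_elsewhere: bool,
    version: tuple[int, int, int],
) -> bool:
    """Hypothetical helper: True if the design or deck is deleted too.

    title and mentions_artifacts describe the confirmation. changed_elsewhere
    is True if you also changed the design or deck in another conversation.
    """
    if not (mentions_artifacts or title == "Delete chat"):
        return False  # stays on the Artifacts page
    if changed_elsewhere and version >= (20, 3155, 0):
        return False  # later versions keep ones changed in another conversation
    return True


# The same deck, changed in another conversation, on two versions.
print(deleted_with_conversation("Delete chat", False, True, (20, 3155, 0)))  # False
print(deleted_with_conversation("Delete chat", False, True, (20, 0, 0)))  # True
```

As the second call shows, changing a design or deck in another conversation does not protect it in versions earlier than 20.3155.0.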

## Turn on Design and Slides

1. As a tenant administrator or organization owner, go to **Settings > Config** in the admin portal.
2. Under **Product availability > Artifact types**, expand [**Design**](/docs/government/config/settings#design-in-claude-desktop) or [**Slides**](/docs/government/config/settings#slides-in-claude-desktop), turn on its switch, and click **Save changes**.
3. To turn on both, repeat step 2 for the other setting.

Members get the change when they [restart Claude Desktop](/docs/government/config/overview#when-changes-take-effect). To turn a switch on for some members only, see [Turn a feature on for one group](/docs/government/config/overview#turn-a-feature-on-for-one-group).