# Import your data from Claude for Government Web
Source: https://claude.com/docs/government/desktop/import

Copy your conversations, projects, and files from Claude for Government Web into Claude Desktop, or move your Claude Desktop data to another computer.

> **Who this is for:** Anyone who used Claude for Government Web (the web app) and now uses Claude Desktop connected to Claude for Government, and anyone [moving Claude Desktop to another computer](#move-your-data-to-another-computer).

The import copies your conversations, their attached files, and the projects you created, with their instructions and the files you added to them. Files that other people added to your projects stay behind, and so do files you added to someone else's project.

## Before you begin

Video: Signing in for the first time (1 min 19 s). Narrated with an AI-generated voice, with on-screen captions.

> **Transcript**
>
> Your agency sets up Claude Desktop. You sign in with your work account. No separate Claude account is needed.
>
> Open Claude, and select Sign in with your organization.
>
> Claude shows a pairing code and opens your browser.
>
> In the browser, enter your work email and select Continue. Then sign in the way you always do at your agency.
>
> Next comes the system-use notification. Read it, and acknowledge it.
>
> Check that the code in the browser matches the one in Claude, then select Approve.
>
> Go back to Claude. If it asks you to confirm the account, check that the email address is yours, and select Continue.
>
> If Claude asks what kind of work you do, pick a role and select Continue. If a guided setup starts, follow it or select New in the sidebar. On the home screen, type what you need in the message box. The model picker lists the models your organization gives you.
>
> If your organization gives you Code, use it for software work.
>
> If you can sign in but the model picker is empty, ask your organization's owner to check your access.

* **Claude Desktop is up to date.** Update Claude Desktop to version 4.29.0 or later and restart it, or ask your IT administrator to update it.
* **You had an account on the web app.** Its work email address must match the one on your account in Claude Desktop.
* **Your computer has enough free disk space.** Plan for 10 GB free.
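
If you'd like to check these requirements with a script, here is a minimal sketch. The functions are hypothetical and aren't part of Claude Desktop. It assumes that you type in the app version and both email addresses yourself and that 10 GB means decimal gigabytes. It checks free space on the disk that holds your home folder.

```python
import shutil
from pathlib import Path

MIN_VERSION = (4, 29, 0)      # from the requirements above
MIN_FREE_BYTES = 10 * 10**9   # assumption: 10 GB in decimal gigabytes


def parse_version(text: str) -> tuple[int, ...]:
    """Turn "4.29.0" into (4, 29, 0) so each part compares as a number."""
    return tuple(int(part) for part in text.split("."))


def home_free_bytes() -> int:
    """Free space on the disk that holds your home folder."""
    return shutil.disk_usage(Path.home()).free


def preflight(version: str, web_email: str, desktop_email: str,
              free_bytes: int) -> list[str]:
    """Hypothetical check: return one message per unmet requirement."""
    problems = []
    if parse_version(version) < MIN_VERSION:
        problems.append("update Claude Desktop")
    if web_email.strip() != desktop_email.strip():
        problems.append("email addresses differ")
    if free_bytes < MIN_FREE_BYTES:
        problems.append("free up disk space")
    return problems
```

For example, call `preflight("4.29.0", "you@agency.example", "you@agency.example", home_free_bytes())`. Versions are compared as numbers because, compared as text, `4.100.0` would sort before `4.29.0`.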

> **For administrators:** If a member's app is up to date but its **Import & export** page is missing or says import is off, contact your Anthropic representative. Claude Desktop has to download a component to run the import, so on a network that blocks `downloads.claude.ai`, deploy the offline installer described under [Installer and packaging](/docs/government/deploy-desktop/windows-checklist#installer-and-packaging) in the Windows fleet checklist.
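
For a rough first check of whether a computer can reach that host, you could open a TCP connection to it. This is a minimal sketch, assuming the download uses HTTPS on port 443. `can_connect` is a hypothetical helper.

```python
import socket


def can_connect(host: str, port: int = 443, timeout: float = 5.0) -> bool:
    """Hypothetical helper: True if a direct TCP connection succeeds.

    Assumption: the download uses HTTPS on port 443.
    """
    try:
        with socket.create_connection((host, port), timeout=timeout):
            return True
    except OSError:
        # Covers DNS failures, refused connections, and timeouts.
        return False
```

Run `can_connect("downloads.claude.ai")` on a member's computer. Treat the result as a hint: it can be `False` on a network that sends traffic through a proxy, and `True` on one that blocks the request after the connection opens.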

## Run the import

Video: Bringing your chats and projects over from Claude for Government Web (1 min 56 s). Narrated with an AI-generated voice, with on-screen captions.

> **Transcript**
>
> If you used Claude for Government Web, you can copy your chats and projects into Claude Desktop. First, make sure Claude Desktop is up to date. Your work email in Claude Desktop must be the one you used on the web app.
>
> In Claude Desktop, open Settings, then Import and export, and select Import.
>
> Select Sign in to Claude for Government Web, then Sign in. Claude shows a one-time code and opens a tab in your browser.
>
> In that tab, enter the code from Claude and approve the request. If you are asked to sign in, use your work account. Then go back to Claude.
>
> Check that the email shown is yours, then select Fetch export, and wait while Claude downloads your chats and projects.
>
> Select Continue, review what will be added, then select Import. When it finishes, the dialog reports what came over. Select Done.
>
> Your conversations appear in the sidebar, and your projects under Projects. Projects other people shared with you do not come over.
>
> To continue an imported conversation, send a message. The first time in each one, Claude asks you to confirm. Select Trust and resume.
>
> A project that had instructions shows a notice, and Claude won't follow them until you accept them. Select Review instructions to edit and save them, or select Use as is.
>
> The import only copies. If the import fails, try it again. If it keeps failing or something is missing, ask your administrator.

You start the import yourself from **Settings**, whenever you are ready. If Claude Desktop's home screen shows a **Pick up where you left off in Claude for Government Web** banner, its **Start import** button takes you to the **Import & export** page in **Settings**. If you click **Skip for now** or close the banner, it can come back a few days later. It stops coming back once you run the import or skip it a few times. Claude Desktop versions earlier than 2.16120.0 hide the banner permanently after one skip.

**1. Open the import dialog**

In Claude Desktop, open **Settings**, then the **Import & export** page, and click **Import…**.

In organizations that also allow [export and import between computers](#move-your-data-to-another-computer), Claude Desktop 6.6395.0 or later opens the dialog on **Choose where to import from**. The web app import is the **From the web** row. The **From another computer** row is for a [zip file](#export-and-import-the-zip-file).

![Claude Desktop settings with Import and export selected and the Import from Claude dialog open on its Source step, headed Choose where to import from. A From the web row has a Sign in to Claude for Government Web button, and a From another computer row has a Choose file button.](https://mintcdn.com/claude-ai/ArGP1lHk5ekvCwKg/images/government/import/import-choose-source.png?fit=max\&auto=format\&n=ArGP1lHk5ekvCwKg\&q=85\&s=3f94c4a6321bf01c895cd27d0d8c32d9)

The first step of the import dialog, in an organization that has both the web app import and the zip file import.

**2. Sign in and enter the code**

Click **Sign in to Claude for Government Web…**, and in the dialog that opens, click **Sign in**. Claude Desktop shows a one-time code, which expires after a few minutes, and opens a tab in your default browser. In that tab, enter the code and approve the request. If you are asked to sign in, use your work account. Then return to Claude Desktop.

**3. Fetch your export**

Check that the email address shown is your work address, then click **Fetch export** and wait for the download to finish.

**4. Start the import**

Click **Continue**, review what will be added, then click **Import**. The import can take a few minutes.

**5. Check the results**

When the dialog reports what it brought over, click **Done**. Imported conversations appear in the sidebar, and imported projects appear under **Projects**.

## Continue an imported conversation

The first time you send a message in an imported conversation, Claude Desktop shows a **Resume imported session?** prompt. Click **Trust and resume** to continue.

## Review imported project instructions

If a project had instructions, open it after the import. Its page shows a notice that the instructions came from an import, and Claude doesn't follow them until you accept them. Click **Review instructions** to edit and save them, or **Use as is** to accept them unchanged. Claude Desktop versions earlier than 1.25927.0 follow imported instructions straight away.

## Remove an import

To remove an import, open **Settings**, then the **Import & export** page. Under **Import history**, click **Remove** next to the import, or **Remove all** to remove every import listed. Before you confirm, the dialog shows how many conversations and projects it will delete. The files of imported projects stay on your computer, by default in `Claude/Projects` in your home folder, until you delete them yourself.
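
To see what is still on disk before you delete anything, you could list the project folders and their sizes. This read-only sketch assumes the default `Claude/Projects` location, and `folder_sizes` is a hypothetical helper.

```python
from pathlib import Path


def folder_sizes(root: Path) -> dict[str, int]:
    """Hypothetical helper: total bytes of files in each subfolder of root."""
    if not root.is_dir():
        return {}
    return {
        folder.name: sum(f.stat().st_size for f in folder.rglob("*") if f.is_file())
        for folder in sorted(root.iterdir())
        if folder.is_dir()
    }


if __name__ == "__main__":
    # Assumption: projects are in the default location.
    projects = Path.home() / "Claude" / "Projects"
    for name, size in folder_sizes(projects).items():
        print(f"{size / 10**6:10.1f} MB  {name}")
```

The list covers every folder there, including projects you still use, so check each one before you delete it.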

Removing a [zip file import](#move-your-data-to-another-computer) leaves its other data on your computer, such as memory and skills.

If you ran both the web app import and a zip file import, removing the older of the two (the lower one under **Import history**) deletes any conversation that's in both. To get it back, run the other import again. If the other import is the web app import, your web app projects then appear twice.

> [!WARNING]
>
> Removing an import also deletes any imported conversation you have continued since, including the new messages, and you cannot undo it.
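
One way to picture how a conversation that's in both imports disappears with the older one: **Remove** deletes the conversations that an import brought, and if you clicked **Import as my own**, a conversation that's in both imports appears once. This toy model doesn't show how Claude Desktop stores its data. All names in it are hypothetical.

```python
def run_import(brought_by: dict[str, str], name: str, conversations: list[str]) -> None:
    """Record the import that brought each conversation."""
    for conversation in conversations:
        brought_by.setdefault(conversation, name)  # one in both imports appears once


def remove_import(brought_by: dict[str, str], name: str) -> None:
    """Delete every conversation that this import brought."""
    for conversation in [c for c, source in brought_by.items() if source == name]:
        del brought_by[conversation]


brought_by: dict[str, str] = {}
run_import(brought_by, "web", ["web-only", "shared"])   # older import
run_import(brought_by, "zip", ["shared", "zip-only"])   # newer import: "shared" appears once

remove_import(brought_by, "web")
print(sorted(brought_by))  # ['zip-only']

run_import(brought_by, "zip", ["shared", "zip-only"])   # run the other import again
print(sorted(brought_by))  # ['shared', 'zip-only']
```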

## Move your data to another computer

Video: Move to a new computer (2 min 38 s). Narrated with an AI-generated voice, with on-screen captions.

> **Transcript**
>
> If your organization allows it, you can move your Claude Desktop data to a new computer. Both computers need an up-to-date Claude Desktop and the same operating system. On your old computer, open the account menu, then select Settings.
>
> Open the Import and export page. If it has no Export button, update Claude Desktop, then ask your administrator. Select Export, then Export again in the dialog, and choose where to save the zip file. If the export skipped anything, the last screen lists it. The zip file is not encrypted, so keep it private.
>
> Copy the zip file to your new computer, in a way that your organization allows. If you use Code, also copy the folders you work in to the same place on the new computer. Open each one in Code and select Trust workspace. Then, in Settings, under Import and export, select Import, then Choose file.
>
> Pick the zip file, select Continue, then select Import. Claude Desktop asks whether the file is your own export. If you made the file yourself, select Import as my own.
>
> When the import finishes, the dialog reports what came over. Select Done.
>
> Your chats appear in the sidebar, and your projects under Projects.
>
> When you choose Import as my own, your conversations come along, with their files and Claude's memory. If your organization allows them, skills you saved, plugins you uploaded, and scheduled tasks come along, turned off.
>
> Claude won't follow imported project instructions until you accept them.
>
> Some data stays behind, such as sign-ins, connectors, and folders you added to a project or task.
>
> Why not just import from Claude for Government Web? That import brings only what was in the web app, not your work in Claude Desktop.
>
> If you ran the Web import on your old computer, the zip file also carries the chats and projects from the web app.
>
> You can use both imports. If the Web import already ran on the new computer, Claude Desktop lists the projects that are in both. Select Merge into existing, so each project appears once.
>
> To continue an imported chat, send your message. The first time in each one, Claude asks you to confirm. Select Trust and resume to continue.
>
> This is a copy, not a sync. Your data stays on the old computer, so keep that computer until you finish the move.
>
> Delete every copy of the zip file when you no longer need it.

You can export your Claude Desktop data to a zip file and import the file on another computer. Check these requirements first:

* **Your organization allows the move.** In Claude Desktop, **Settings > Import & export** shows an **Export…** button.
* **Both computers run Claude Desktop 6.6395.0 or later**, on the same operating system (macOS, Windows, or Linux).
* **You're signed in to the same tenant on both computers.** A [tenant](/docs/government/overview#tenant) is your agency's Claude for Government deployment.

If your organization doesn't allow the move, ask your IT administrator to [copy your data](/docs/third-party/claude-desktop/move-to-new-device#copy-the-data-to-the-new-device) before you use Claude on the new computer, because the copy replaces any Claude Desktop data already there.
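
The three requirements can be sketched as one check across both computers. The `Computer` record, its fields, and `move_blockers` are hypothetical, and the sketch assumes you fill in the values by hand.

```python
from dataclasses import dataclass

MIN_VERSION = (6, 6395, 0)  # from the requirements above


@dataclass(frozen=True)
class Computer:
    """Hypothetical record; you enter these values yourself."""
    version: tuple[int, int, int]
    os_name: str  # "macOS", "Windows", or "Linux"
    tenant: str


def move_blockers(old: Computer, new: Computer, export_allowed: bool) -> list[str]:
    """Return one message per unmet requirement; an empty list means go ahead."""
    blockers = []
    if not export_allowed:
        blockers.append("organization doesn't allow the move")
    if min(old.version, new.version) < MIN_VERSION:
        blockers.append("update Claude Desktop")
    if old.os_name != new.os_name:
        blockers.append("operating systems differ")
    if old.tenant != new.tenant:
        blockers.append("tenants differ")
    return blockers


old = Computer((6, 6395, 0), "Windows", "my-agency")
new = Computer((6, 6395, 0), "macOS", "my-agency")
print(move_blockers(old, new, export_allowed=True))  # ['operating systems differ']
```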

> **For administrators:** To allow the move, a tenant administrator or organization owner opens **Settings > Config > Product availability** in the admin portal and turns on the [**Export and import between computers**](/docs/government/config/settings#export-and-import-between-computers) switch. Use it in place of the [`claudeAiImport` keys](/docs/third-party/claude-desktop/move-to-new-device#turn-on-export-and-import) that other deployments set. Skills, scheduled tasks, plugins, and local MCP servers also each need their own switch turned on, in that order: [**Let members create skills**](/docs/government/config/settings#let-members-create-skills), [**Scheduled tasks**](/docs/government/config/settings#scheduled-tasks), [**Let members add their own plugins**](/docs/government/config/settings#let-members-add-their-own-plugins), and [**Let members add their own connectors**](/docs/government/config/settings#let-members-add-their-own-connectors).
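
As a planning aid, the link between each kind of data and its switch can be written as a lookup. The switch names come from the note for administrators. The function is a hypothetical sketch and doesn't read or change anything in the admin portal.

```python
BASE_SWITCH = "Export and import between computers"
SWITCH_FOR = {
    "skills": "Let members create skills",
    "scheduled tasks": "Scheduled tasks",
    "plugins": "Let members add their own plugins",
    "local MCP servers": "Let members add their own connectors",
}


def switches_to_turn_on(kinds: list[str], already_on: set[str]) -> list[str]:
    """Hypothetical helper: switches still off for the kinds you want to move."""
    needed = [BASE_SWITCH] + [SWITCH_FOR[kind] for kind in kinds]
    return [switch for switch in needed if switch not in already_on]


print(switches_to_turn_on(["skills"], {BASE_SWITCH}))  # ['Let members create skills']
```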

### Whose data the zip file holds

The zip file holds the Claude Desktop data of the Windows, macOS, or Linux account you're logged in to, and only what's stored on the computer you export from.

* **Shared computer accounts**: people who log in to a computer with the same account [share one history](/docs/government/security/security-and-data-handling#is-local-history-kept-separate-for-each-organization), so the zip file holds their data too
* **Your tenant**: the zip file carries your tenant's ID as a label, and the import checks that it matches the tenant you're signed in to

### What the zip file includes

> [!WARNING]
>
> The zip file isn't encrypted. Anyone who has it can read it, including any passwords or keys written in your data, such as in a chat, a file, or a local MCP server's arguments.
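
Because the file isn't encrypted, any zip tool can read it. This minimal sketch lists the entries that contain text that looks like a credential. The pattern and the function are hypothetical, and the sketch assumes nothing about how the export is laid out inside the zip file.

```python
import re
import zipfile

# Assumption: a rough pattern for text such as API_KEY=... or "token": ...
SECRET_HINT = re.compile(
    rb"(password|secret|api[_-]?key|token)[\"']?\s*[:=]", re.IGNORECASE
)


def entries_with_secret_hints(zip_path: str) -> list[str]:
    """Hypothetical helper: names of entries with a line matching the pattern."""
    hits = []
    with zipfile.ZipFile(zip_path) as archive:
        for info in archive.infolist():
            if info.is_dir():
                continue
            with archive.open(info) as entry:
                # Read line by line; any() stops at the first match.
                if any(SECRET_HINT.search(line) for line in entry):
                    hits.append(info.filename)
    return hits
```

The function returns entry names only, so it doesn't print the secrets themselves. An empty result doesn't mean the file is safe to share, because the pattern misses anything written another way.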

| Data | What goes in the zip file | Your step on the new computer |
| - | - | - |
| Chats and Cowork tasks | The ones in the date range you select, archived tasks included, with their attached files, output files, and what Claude read from files and connectors | [Trust each one](#continue-an-imported-conversation) the first time you continue it |
| Code sessions | The history of the ones in the date range, archived ones included, without their folders | [Copy and trust each folder](/docs/third-party/claude-desktop/move-to-new-device#import-your-data-on-the-new-device) before you import |
| Projects | Your projects, their instructions, and a project's files if its folder is directly inside Claude Desktop's `Projects` folder, by default `Claude/Projects` in your home folder | [Accept the instructions](#review-imported-project-instructions). To use the files in Chat, [add the folder again and start a new chat](/docs/third-party/claude-desktop/import#make-an-imported-project-folder-readable-in-chat). |
| Memory and preferences | Your memory and some app preferences | None |
| Skills, plugins, and scheduled tasks | Skills you saved, plugins you uploaded, and your scheduled tasks | [Turn on the ones you want](/docs/third-party/claude-desktop/move-to-new-device#turn-on-imported-plugins-skills-and-scheduled-tasks). Each kind imports only if your organization allows it. |
| Local MCP servers | The commands and arguments of servers you added under **Settings > Developer**, if your organization allows them | Click **Add** only if you recognize every command, because the servers start right away. Then [enter their environment variable values again](/docs/third-party/claude-desktop/move-to-new-device#set-up-imported-local-mcp-servers). |
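
For project files, "directly inside" means that the project folder's parent is the `Projects` folder itself. This sketch shows that reading of the rule with hypothetical paths and a hypothetical helper. It compares paths only and doesn't follow links.

```python
from pathlib import PurePath, PurePosixPath


def files_go_in_zip(project_folder: PurePath, projects_root: PurePath) -> bool:
    """Hypothetical helper: True only for a direct child of projects_root."""
    return project_folder.parent == projects_root


root = PurePosixPath("/home/you/Claude/Projects")  # hypothetical home folder
print(files_go_in_zip(root / "budget", root))                    # True
print(files_go_in_zip(root / "team" / "budget", root))           # False
print(files_go_in_zip(PurePosixPath("/home/you/budget"), root))  # False
```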

### What the zip file leaves out

The zip file leaves out data such as:

* **Access**: sign-ins and their tokens, connectors, and tool permissions such as **Always allow**
* **Project details**: a project's description, links, and hidden files such as `.env`
* **Other folders**: folders you added to a project or task, apart from their paths
* **Artifacts**: the artifacts that Claude made, apart from the output files that Claude built them from (to keep a design or deck, [export it](/docs/government/desktop/design-and-slides#export-a-design-or-deck) first)
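
To find the hidden files in a project folder so that you can copy them yourself, you could use a sketch like this one. It assumes that "hidden" means a name that starts with a dot, as `.env` does, and it reports hidden folders too. `hidden_entries` is a hypothetical helper.

```python
import os
from pathlib import Path


def hidden_entries(project: Path) -> list[str]:
    """Hypothetical helper: hidden files and folders, relative to project."""
    found = []
    for folder, dirs, files in os.walk(project):
        for name in dirs + files:
            if name.startswith("."):  # assumption: a leading dot means hidden
                found.append((Path(folder) / name).relative_to(project).as_posix())
        # Report a hidden folder once instead of walking into it.
        dirs[:] = [d for d in dirs if not d.startswith(".")]
    return sorted(found)
```

Files such as `.env` often hold keys, so copy them only in a way that your organization allows.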

A Code session that you started without choosing a folder [doesn't move](/docs/third-party/claude-desktop/move-to-new-device#problems-when-you-move-to-another-device). Before you give up the old computer, save the files you need from these sessions.

For size limits and more detail, see [What a Claude Desktop export moves](/docs/third-party/claude-desktop/move-to-new-device#what-a-claude-desktop-export-moves).

### Export and import the zip file

The import adds to the data on the new computer and replaces nothing. A skill, plugin, local MCP server, or memory note that already has the same name there stays as it is.
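
In other words, when names collide, the new computer's copy wins. This toy sketch models that rule with hypothetical skill names and doesn't reflect how Claude Desktop stores them.

```python
def add_without_replacing(existing: dict[str, str],
                          imported: dict[str, str]) -> dict[str, str]:
    """Hypothetical model: later keys win, so existing items are kept."""
    return {**imported, **existing}


merged = add_without_replacing(
    existing={"summarize": "new computer"},
    imported={"summarize": "zip file", "translate": "zip file"},
)
print(merged["summarize"])  # new computer
print(merged["translate"])  # zip file
```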

1. On the old computer, follow [Export your data from the old device](/docs/third-party/claude-desktop/move-to-new-device#export-your-data-from-the-old-device).
2. On the new computer, follow [Import your data on the new device](/docs/third-party/claude-desktop/move-to-new-device#import-your-data-on-the-new-device). In organizations that also have the [web app import](#run-the-import), the import dialog opens on **Choose where to import from**. Click **Choose file…** in the **From another computer** row.
3. When Claude Desktop asks whether the file is your own export, click **Import as my own**. **Import sessions only** is for a file that someone else made. Come back to this page if a dialog asks about projects.
4. If the [web app import](#run-the-import) already brought some of the zip file's projects to this computer, another dialog lists them after you click **Import as my own**. Click **Merge into existing** so that each project appears once. Your answer applies to every project listed. Where a file or the instructions differ, the zip file's version goes in a `From the imported file` folder inside the project's folder.
5. If a project that you created yourself on this computer has the same name as one in the zip file, the [**Duplicates** step](/docs/third-party/claude-desktop/import#if-a-project-already-exists) lists it after the import finishes. Click **Keep separate** to keep the imported project whole. In this step, **Merge into existing** moves the imported project's chats and memory into yours. It leaves the files in a folder outside your project, and drops the instructions if your project has its own.

You can run the web app import on the new computer as well. If you clicked **Import as my own**, a conversation that's in both imports appears once. If you continued it on the old computer, it can appear twice: once as it was in the web app, and once with your later messages.

## Troubleshooting

| What you see | Likely cause | What to do |
| - | - | - |
| Your export exceeds the import size limit | You have more data than the import can bring over | Update Claude Desktop to 4.29.0 or later, then run the import again. If you still see this message, contact your administrator, who can ask Anthropic for help |
| The account does not match your organization | You signed in with a different account or organization | Click **Sign in** in the dialog again and use your work account in the browser tab |
| **Settings** has no **Import & export** page, or the page says import is off | Your app is out of date, or Anthropic has not yet enabled the import for your organization | Update Claude Desktop to the latest version. If that doesn't fix it, contact your administrator, who can ask Anthropic to enable it |
| The import dialog has no **Sign in to Claude for Government Web…** button | Anthropic hasn't enabled the web app import for your organization | Contact your administrator, who can ask Anthropic to enable it |
| Not enough disk space to finish the import | The disk filled up during the import | Free up disk space, then run the import again. Conversations that already arrived are skipped |
| You want to export, but the **Import & export** page or its **Export…** button is missing | Your app is out of date, or your organization hasn't turned on export and import | Update Claude Desktop to the latest version. If it's still missing, ask your administrator to turn on **Export and import between computers** |
| That export was made in another organization | The zip file wasn't exported in the tenant you're signed in to | Choose a zip file that was exported in your tenant |
| Not allowed by your organization | Your organization doesn't allow that kind of data | If you need that data, ask your administrator to allow it. Then restart Claude Desktop, import the same zip file again, and click **Import as my own** |
| Your local MCP servers are missing, and the import's last screen doesn't mention them | Your organization didn't allow them when you exported | After your administrator allows them, restart Claude Desktop on both computers, export again, and import the new zip file |
| Cowork tasks from the zip file are missing from the sidebar | You archived them on the old computer, so they arrive archived | Where your Cowork tasks are listed, hover over **Recents** in the sidebar and click the filter icon, **Filter and group recents**. Then select **Status > Archived** |
| Code sessions from the zip file are missing from the sidebar | You archived them on the old computer, so they arrive archived | In the **Code** tab, hover over the heading above the session list and click the **Group and sort** icon. Then click **View all**, then **Archived** |
| An artifact in a chat or task from the zip file opens an empty side panel | The zip file [leaves artifacts out](#what-the-zip-file-leaves-out) | In that chat or task, ask Claude to make the artifact again |
| Your sessions arrived from the zip file, but other data such as memory, skills, and project files didn't | You chose **Import sessions only** when Claude Desktop asked whether the file is your own export | If you still have the zip file, [remove the import](#remove-an-import) named **Claude Desktop export**, which also deletes anything that you added to the imported sessions since. Then [import the same zip file again](#export-and-import-the-zip-file) and click **Import as my own**. If you don't remove the import first, the other data still arrives, but conversations or projects from the web app import can appear twice |

For other problems with a zip file, see [Problems when you move to another device](/docs/third-party/claude-desktop/move-to-new-device#problems-when-you-move-to-another-device). For anything else, try the import again. If it keeps failing, contact your administrator.

## Things to know

* **You can run the web app import again, on this computer or another.** Conversations already there are skipped. For conversations that came in a zip file, see [Export and import the zip file](#export-and-import-the-zip-file). The import brings only what was in the web app, not your work since then in Claude Desktop.
* **Conversations can arrive as Cowork tasks.** If your organization's [settings](/docs/government/config/settings#product-availability) don't give you Chat when you run the import, your conversations are imported as Cowork tasks instead. If Cowork is also off, they don't appear in the sidebar, so ask your administrator for [Cowork](/docs/government/config/settings#cowork-in-claude-desktop). Claude Desktop versions earlier than 1.28929.0 always import them as Cowork tasks.
* **You can't import projects other people shared with you.** You also can't import anything from claude.ai or other AI assistants.
* **In Chat, Claude can't read a folder that the import attached to a project until you add the folder to the project again.** For the steps, see [Make an imported project folder readable in Chat](/docs/third-party/claude-desktop/import#make-an-imported-project-folder-readable-in-chat).
* **Claude Desktop has no shared projects.** If your team used one in the web app, see [Replace shared projects from Claude for Government Web](/docs/government/replace-shared-projects).
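
The rule for when conversations arrive as Cowork tasks can be sketched as a short decision. The function and its parameters are hypothetical.

```python
CHAT_IMPORT_VERSION = (1, 28929, 0)  # earlier versions always use Cowork tasks


def import_destination(version: tuple[int, int, int],
                       chat_on: bool, cowork_on: bool) -> str:
    """Hypothetical helper: where imported conversations end up."""
    if version < CHAT_IMPORT_VERSION:
        return "Cowork tasks"
    if chat_on:
        return "Chat"
    if cowork_on:
        return "Cowork tasks"
    return "Cowork tasks, not in the sidebar"


print(import_destination((4, 29, 0), chat_on=False, cowork_on=True))  # Cowork tasks
```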