# Models in Claude Desktop
Source: https://claude.com/docs/government/desktop/models

Switch models in Claude Desktop on Claude for Government, see what the 1M context window does, and find out what controls which models you see.

> **Who this is for:** Anyone who uses Claude Desktop in Claude for Government. The last section is for administrators.

The model picker shows which Claude model answers you and lets you switch to another. Which models it lists depends on the [seat tier](/docs/government/account/profile) your organization has assigned to you, so a colleague may see a different list.

If a model is removed from your tier, it stops working immediately, and the app may show **Access denied** or say that the model isn't available to you. Fully quit and reopen the app to update the picker, then choose another model.

Some models need a newer version of Claude Desktop. If an error says so, or if you are missing a model that a colleague on the same seat tier has, update Claude Desktop or ask your IT administrator to update it.

## Larger context window

The context window is how much of a conversation Claude can keep in view at once, measured in tokens (a token is a short piece of text, roughly a word or part of one). Some models offer a window of about one million tokens (1M), and new conversations and tasks on such a model use it.

> [!NOTE]
>
> In versions of Claude Desktop earlier than 2.31226.0, a model that offers the 1M window appears twice in the picker. To be sure you get the larger window, check that the entry marked **1M context window** (or **1M** in Code) is selected when you start new work.
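
To tell whether this note applies to an installed version, compare the version numbers part by part. Here is a minimal sketch, assuming versions are plain dot-separated numbers like 2.31226.0. The function names and the sample versions other than 2.31226.0 are hypothetical.

```python
def parse_version(version: str) -> tuple[int, ...]:
    """Split a dotted version such as '2.31226.0' into integers."""
    # Assumption: every part is a plain number, with no suffix such as "-beta".
    return tuple(int(part) for part in version.split("."))


# Versions earlier than this one list a 1M model twice.
THRESHOLD = parse_version("2.31226.0")


def lists_model_twice(installed: str) -> bool:
    """Hypothetical helper: True if `installed` is older than the threshold."""
    # Tuples compare element by element, so each part is compared as a number.
    return parse_version(installed) < THRESHOLD


print(lists_model_twice("2.9999.0"))   # True (hypothetical older version)
print(lists_model_twice("2.31226.0"))  # False
```

The parts are compared as numbers because comparing them as text would rank `2.9999.0` after `2.31226.0`, even though 9999 is smaller than 31226.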

When a conversation or task gets long, Claude summarizes the earlier part to make room and carries on from the summary. The app calls this compacting. With a 1M window, compacting happens later than with a window of about 200,000 tokens (200K). Until Claude compacts, each message sends the whole conversation, so a longer conversation uses more of your [allowance](/docs/government/account/usage) and responses can take longer to start.
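
The sketch below illustrates why compacting later means more tokens are sent overall. It is a simplified model, not how the app actually works: it assumes every message adds the same number of tokens, that compacting happens only when the next message would overflow the window, and that the summary has a fixed size. The function name and the message and summary sizes are hypothetical, and the totals count tokens sent rather than how your allowance is measured.

```python
def simulate(messages: int, tokens_per_message: int,
             window: int, summary_tokens: int) -> tuple[int, int]:
    """Hypothetical model: return (total tokens sent, number of compactions)."""
    context = 0      # size of the conversation currently in view
    total_sent = 0   # running sum of tokens sent across all messages
    compactions = 0
    for _ in range(messages):
        # Assumption: compact only when the next message would not fit.
        if context + tokens_per_message > window:
            context = summary_tokens  # earlier part is replaced by a summary
            compactions += 1
        context += tokens_per_message
        total_sent += context  # each message sends the whole conversation
    return total_sent, compactions


# Assumed sizes: 100 messages of 5,000 tokens each, 10,000-token summary.
print(simulate(100, 5_000, 200_000, 10_000))    # (9670000, 2)
print(simulate(100, 5_000, 1_000_000, 10_000))  # (25250000, 0)
```

Under these assumptions, the 1M window keeps the full conversation in view without compacting, but it sends more tokens in total than the 200K window, which compacts twice.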

You may see a note that begins **This conversation is long** and shows the conversation's size in tokens. The note doesn't end the conversation, so you can keep going.

## Fast mode

Claude Code's [fast mode](https://code.claude.com/docs/en/fast-mode) isn't available in Claude for Government.

## Model availability for administrators

The models a member sees come from the **Allowed models** of their [seat tier](/docs/government/org-admin/seat-tiers). Anthropic sets whether each model offers the [1M context window](#larger-context-window); it isn't a setting in the admin portal.

When you change a tier's allowed models, access changes straight away, but a member's model picker shows the change only the next time they start Claude Desktop. After you remove a model, have members fully quit and reopen the app.
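
The gap between access and the picker can be pictured with a minimal sketch, assuming the picker behaves like a copy of the allowed models taken at startup while access follows the tier's current list. The classes, methods, and model names are hypothetical and don't correspond to a real API.

```python
class SeatTier:
    """Hypothetical stand-in for a tier's Allowed models setting."""

    def __init__(self, allowed_models: list[str]) -> None:
        self.allowed_models = set(allowed_models)


class DesktopApp:
    """Hypothetical stand-in for a member's Claude Desktop."""

    def __init__(self, tier: SeatTier) -> None:
        self.tier = tier
        self.picker: list[str] = []
        self.restart()

    def restart(self) -> None:
        # Assumption: the picker is refreshed only when the app starts.
        self.picker = sorted(self.tier.allowed_models)

    def can_use(self, model: str) -> bool:
        # Access reads the tier's current list, so changes apply immediately.
        return model in self.tier.allowed_models


tier = SeatTier(["model-a", "model-b"])  # hypothetical model names
app = DesktopApp(tier)

tier.allowed_models.remove("model-b")  # an administrator removes a model
print(app.picker)              # ['model-a', 'model-b'] (still listed)
print(app.can_use("model-b"))  # False

app.restart()                  # the member fully quits and reopens the app
print(app.picker)              # ['model-a']
```

Between the removal and the restart, the member can still select a model that no longer works, which is when an error such as **Access denied** can appear.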

If your agency keeps devices on an older version of Claude Desktop, keep allowing the models that members on those devices use today, because newer models can require a newer version of the app.