# Plugins in Claude Desktop
Source: https://claude.com/docs/government/desktop/plugins

Find, install, create, and remove plugins in Claude Desktop for Claude for Government, and understand what plugins add in this deployment.

> **Who this is for:** Anyone who uses Claude Desktop in Claude for Government and wants to find, install, or create plugins.

A plugin is a package that adds capabilities such as skills, slash commands, sub-agents, and hooks to Claude in a single step. Plugins work in Cowork and in Code. Skills from your organization's plugins also work in Chat, on Claude Desktop 1.44121.4 or later. To learn what else a plugin adds in Chat, see [What a Chat conversation can reach](/docs/third-party/claude-desktop/chat#what-a-chat-conversation-can-reach).

Video: Connectors, plugins, and skills from your agency (1 min 31 s). Narrated with an AI-generated voice, with on-screen captions.

[Transcript](/docs/government/desktop/video-walkthroughs#connectors-plugins-and-skills-from-your-agency)

## Find and install plugins

Claude for Government does not include a public plugin marketplace; your administrators add your organization's plugins. To find them, go to **Plugins** in the sidebar. **Your plugins** lists the plugins you have installed, and the list below it shows the plugins your administrators have made available to you. To see either list in full, select **Show all** next to it. To install a plugin, open it and click **Add**.

> [!NOTE]
>
> - On Claude Desktop versions earlier than 19.9903.0, select **Discover** on that page to see your administrators' plugins.
> - On versions earlier than 18.57950.0, the sidebar item is **Customize**, and your plugins are on its **Plugins** tab.
> - On versions earlier than 18.35363.0, also select the **Organization** tab in **Discover**.
> - On versions earlier than 2.2553.0, **Discover** is called **Browse**.
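
Because an older version can fall under several of these cutoffs at once, the following minimal sketch shows how they might combine into one navigation path. It assumes that the cutoffs are cumulative and that version numbers compare numerically, part by part. The function names are hypothetical and are not part of Claude Desktop.

```python
def parse_version(text: str) -> tuple[int, ...]:
    """Hypothetical helper: turn "18.57950.0" into (18, 57950, 0)."""
    # Assumption: versions compare numerically, one dotted part at a time.
    return tuple(int(part) for part in text.split("."))


def path_to_org_plugins(version: str) -> list[str]:
    """Hypothetical helper: list the items to select, in order."""
    v = parse_version(version)

    # Before 18.57950.0, the sidebar item is Customize, with a Plugins tab.
    steps = ["Customize", "Plugins"] if v < (18, 57950, 0) else ["Plugins"]

    # Before 19.9903.0, open Discover (called Browse before 2.2553.0).
    if v < (19, 9903, 0):
        steps.append("Browse" if v < (2, 2553, 0) else "Discover")

    # Assumption: cutoffs are cumulative, so this step adds to the ones above.
    if v < (18, 35363, 0):
        steps.append("Organization")

    return steps


print(" > ".join(path_to_org_plugins("19.9903.0")))  # Plugins
print(" > ".join(path_to_org_plugins("1.44121.4")))  # Customize > Plugins > Browse > Organization
```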

A plugin your administrators set to install automatically is already installed. A plugin they offer for you to choose stays available until you install it. If a plugin you expect is missing, ask your organization's owner.

If your administrators let you add your own plugins, go to **Plugins** and click **Add** to install a plugin from its `.zip` file or have Claude build one. A plugin you upload or create is added only on the device you are using. Claude Desktop shows a notice reminding you to install only plugins you trust, since uploaded plugins are not controlled by Anthropic.
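
The following minimal sketch packages a one-skill plugin as a `.zip` file and then lists the archive's contents. It assumes the Claude Code plugin layout (a `.claude-plugin/plugin.json` manifest and a `skills/<name>/SKILL.md` file) placed at the root of the archive; confirm that layout before you rely on it. The plugin name, skill name, skill text, and function names are hypothetical.

```python
import json
import tempfile
import zipfile
from pathlib import Path


def build_plugin_zip(out_path: Path) -> Path:
    """Hypothetical helper: write a one-skill plugin to out_path."""
    # Hypothetical manifest values.
    manifest = {
        "name": "meeting-notes",
        "version": "0.1.0",
        "description": "Summarizes meeting notes.",
    }
    # Hypothetical skill: YAML front matter followed by instructions.
    skill = (
        "---\n"
        "name: summarize-notes\n"
        "description: Summarize meeting notes into action items.\n"
        "---\n"
        "List each action item with its owner.\n"
    )
    # Assumption: these paths sit at the root of the archive.
    with zipfile.ZipFile(out_path, "w", zipfile.ZIP_DEFLATED) as archive:
        archive.writestr(".claude-plugin/plugin.json", json.dumps(manifest, indent=2))
        archive.writestr("skills/summarize-notes/SKILL.md", skill)
    return out_path


def list_contents(zip_path: Path) -> list[str]:
    """Hypothetical helper: return the sorted file names inside a .zip file."""
    with zipfile.ZipFile(zip_path) as archive:
        return sorted(archive.namelist())


plugin_zip = build_plugin_zip(Path(tempfile.mkdtemp()) / "meeting-notes.zip")
for name in list_contents(plugin_zip):
    print(name)
```

Listing the files this way also works on a `.zip` file someone else gave you, so you can see what it contains before you upload it.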

If your administrators let you create skills but not add your own plugins, the upload and create options under **Add** let you [add skills](/docs/government/desktop/skills#create-and-manage-skills) only.

If your administrators let you add plugin marketplaces, which are catalogs of plugins from other sources, go to **Plugins** and select **Add > Add marketplace** to add one. Whether a marketplace you add can be downloaded depends on your agency's network and on the settings your administrators choose.

## Manage installed plugins

Go to **Plugins** and open an installed plugin to see what it provides, turn it on or off, or remove it. Plugins you remove stay removed on this device, including ones your administrators set to install automatically.

## What plugins add in Claude for Government

A plugin's hooks run on your machine at defined points during a session. The connectors your administrators provide appear under **Plugins > Connectors**. A plugin can also declare connectors of its own, but whether those connectors connect depends on the settings your administrators choose.
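
To illustrate how a hook pairs a point in the session with a command on your machine, the following minimal sketch writes a hook definition and then lists the commands it declares. It assumes the Claude Code hooks format (a `hooks/hooks.json` file, the `PostToolUse` event, and the `Write` and `Edit` tool names) and a POSIX shell. The log file and function names are hypothetical.

```python
import json
import tempfile
from pathlib import Path


def write_hooks(plugin_dir: Path) -> Path:
    """Hypothetical helper: write a hook that logs the time after file edits."""
    # Assumption: Claude Code hooks format, keyed by event name.
    config = {
        "hooks": {
            "PostToolUse": [
                {
                    "matcher": "Write|Edit",  # tools that trigger this hook
                    "hooks": [
                        # Hypothetical local command (POSIX shell assumed).
                        {"type": "command", "command": 'date >> "$HOME/edits.log"'}
                    ],
                }
            ]
        }
    }
    path = plugin_dir / "hooks" / "hooks.json"
    path.parent.mkdir(parents=True, exist_ok=True)
    path.write_text(json.dumps(config, indent=2), encoding="utf-8")
    return path


def list_commands(hooks_path: Path) -> list[tuple[str, str]]:
    """Hypothetical helper: return (event, command) pairs without running them."""
    config = json.loads(hooks_path.read_text(encoding="utf-8"))
    return [
        (event, hook["command"])
        for event, groups in config["hooks"].items()
        for group in groups
        for hook in group["hooks"]
        if hook.get("type") == "command"
    ]


hooks_file = write_hooks(Path(tempfile.mkdtemp()))
for event, command in list_commands(hooks_file):
    print(f"{event}: {command}")
```

Because hook commands run locally, reading them before you install a plugin shows what the plugin would execute on your device.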