# Skills in Claude Desktop
Source: https://claude.com/docs/government/desktop/skills

Skills in Claude Desktop for Claude for Government: where they come from, how to create and manage your own, and how administrators distribute them.

> **Who this is for:** Anyone who uses Claude Desktop in Claude for Government. The last section is for administrators who distribute skills to members.

A skill is a set of instructions, with optional scripts and resources, that Claude loads when a task matches it. With a skill, you teach Claude a workflow once and reuse it.

## Where skills come from

In Claude for Government, your skills come from these places:

* Skills you create or upload yourself.
* Skills bundled in plugins that your administrators deliver. These skills arrive with the plugin, as described in [Plugins in Claude Desktop](/docs/government/desktop/plugins).
* Skills that ship with Claude Desktop for common document tasks, such as working with spreadsheets and presentations. Claude loads these skills automatically when a task calls for them.

## Create and manage skills

Go to **Plugins > Skills** (**Customize > Skills** on [earlier versions](/docs/government/desktop/plugins#find-and-install-plugins) of Claude Desktop) to see your skills and to turn on or off the ones you created or uploaded.

If your administrators let you create skills, select **Add** on that page, then select **Create a plugin** to write a skill or **Upload plugin** to upload a skill file. You can also ask Claude to save a workflow as a skill while you work on a task. The [skill authoring guide](/docs/skills/how-to) describes the file format for skills you write yourself.
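
To give a rough idea of a hand-written skill, here is a minimal sketch that writes a `SKILL.md` file into its own folder. It assumes the file starts with YAML front matter that holds a `name` and a `description`, followed by Markdown instructions; check the authoring guide for the exact format. The skill name `weekly-summary`, its text, and the `write_skill` helper are hypothetical.

```python
from pathlib import Path

# Hypothetical skill name, also used here as the folder name.
SKILL_NAME = "weekly-summary"

# Assumption: SKILL.md starts with YAML front matter (name, description)
# followed by the instructions in Markdown. The content is hypothetical.
SKILL_MD = f"""\
---
name: {SKILL_NAME}
description: Turns meeting notes into a weekly status update. Use when asked for a weekly summary.
---

# Weekly summary

1. Group the notes by project.
2. List decisions first, then open questions.
3. Keep the update to one page.
"""


def write_skill(parent: Path) -> Path:
    """Hypothetical helper: write parent/weekly-summary/SKILL.md and return its path."""
    folder = parent / SKILL_NAME
    folder.mkdir(parents=True, exist_ok=True)
    skill_file = folder / "SKILL.md"
    skill_file.write_text(SKILL_MD, encoding="utf-8")
    return skill_file
```

For example, `write_skill(Path.cwd())` creates the folder in the current directory. Because Claude loads a skill when a task matches it, the sample description says both what the skill does and when to use it.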

If you can create skills, you can also turn instructions you already have into a skill. Give the instructions to Claude in Chat, ask for a file named `SKILL.md`, and select **Save plugin** on the file that Claude shows in the conversation. On Windows, saving or updating a skill this way requires Claude Desktop 4.16336.0 or later.

> [!NOTE]
>
> On Claude Desktop versions earlier than 19.39161.0, select **Create a skill**, **Upload skill**, or **Save skill** instead.

To delete a skill you created or uploaded, open it first. These skills are stored on your device, so they are available only there unless you [move them to another computer](/docs/government/desktop/import#move-your-data-to-another-computer).

### If an uploaded skill is missing files

A skill uploaded on a Claude Desktop version earlier than 2.19675.1 kept only its instructions (`SKILL.md`) and none of its other files. To get those files back, update the app, upload the original file again, and select **Upload and replace**. This overwrites any changes you made to the skill.
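
Before you replace the skill, it can help to confirm that the original file holds the files you are missing. This minimal sketch lists every file in the upload other than `SKILL.md`, assuming the original file is a ZIP archive. The `supporting_files` helper is hypothetical.

```python
import zipfile
from pathlib import Path, PurePosixPath


def supporting_files(archive: Path) -> list:
    """Hypothetical helper: list the files in the archive other than SKILL.md."""
    # Assumption: the original skill file is a ZIP archive.
    with zipfile.ZipFile(archive) as zf:
        return sorted(
            info.filename
            for info in zf.infolist()
            # Skip folder entries and the instructions file itself.
            if not info.is_dir() and PurePosixPath(info.filename).name != "SKILL.md"
        )
```

For example, call `supporting_files(Path("my-skill.zip"))`, where `my-skill.zip` is a hypothetical file name. An empty list means the archive has nothing to restore beyond the instructions.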

## Update a skill in Chat

To change a skill that your administrators delivered, ask them. Claude can't edit a saved skill directly, so to change your own skill in Chat, ask Claude for a new version and apply it yourself:

1. Describe the change. Ask Claude to read the skill's `SKILL.md`, write the whole updated skill to a new file named `SKILL.md`, keep the skill's name, and show you the file.
2. Read the file, select [**Save plugin**](#create-and-manage-skills) or **Update** on it, and confirm. You can't undo the update.
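
Because the update can't be undone, you might compare the two versions before you confirm. This minimal sketch checks that the name is unchanged and shows a line-by-line diff. It assumes you have copied the text of both versions, and that the name is on a `name:` line in YAML front matter at the top of `SKILL.md`. The `skill_name` and `review_update` helpers are hypothetical.

```python
import difflib
import re
from typing import Optional


def skill_name(text: str) -> Optional[str]:
    """Hypothetical helper: return the name from the front matter, or None."""
    # Assumption: front matter sits between two "---" lines at the top of the file.
    match = re.match(r"---\s*\n(.*?)\n---", text, re.DOTALL)
    if match is None:
        return None
    for line in match.group(1).splitlines():
        if line.startswith("name:"):
            # Drop the key, surrounding spaces, and any quotes.
            return line.split(":", 1)[1].strip().strip("\"'")
    return None


def review_update(current: str, updated: str) -> str:
    """Hypothetical helper: reject a renamed skill, otherwise return a unified diff."""
    if skill_name(current) != skill_name(updated):
        raise ValueError("The updated SKILL.md has a different skill name.")
    return "".join(
        difflib.unified_diff(
            current.splitlines(keepends=True),
            updated.splitlines(keepends=True),
            fromfile="current/SKILL.md",
            tofile="updated/SKILL.md",
        )
    )
```

In the diff, lines that start with `-` are removed and lines that start with `+` are added. A long run of removed lines can mean that Claude wrote only part of the skill instead of the whole file.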

## Change a skill that has several files

When you upload new instructions (`SKILL.md`) for a skill, or save a `SKILL.md` that Claude rewrites in Chat, the skill's other files stay as they are. Uploading a `.skill` or `.zip` file that holds several files replaces the whole skill and deletes any file that the upload leaves out. To change or delete a single file:

1. Go to **Plugins > Skills** (**Customize > Skills** on [earlier versions](/docs/government/desktop/plugins#find-and-install-plugins)), and open the skill. In its three-dot menu, select the item that starts with **Show in**.
2. Open the highlighted folder, and change or delete the file.
3. Go back to Claude Desktop, select **View > Reload** (F5 on Windows), and start a new chat.
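
If you plan to upload a whole `.skill` or `.zip` file instead, you might first check which files it leaves out. This minimal sketch compares the skill's folder with the upload. It assumes that a `.skill` file is a ZIP archive and that the folder holding the shallowest `SKILL.md` in the archive is the skill's root. The `files_left_out` helper is hypothetical.

```python
import zipfile
from pathlib import Path, PurePosixPath


def files_left_out(skill_folder: Path, archive: Path) -> list:
    """Hypothetical helper: list files in the folder that the archive doesn't include."""
    installed = {
        path.relative_to(skill_folder).as_posix()
        for path in skill_folder.rglob("*")
        if path.is_file()
    }

    # Assumption: .skill files, like .zip files, are ZIP archives.
    with zipfile.ZipFile(archive) as zf:
        names = [PurePosixPath(i.filename) for i in zf.infolist() if not i.is_dir()]

    instructions = [name for name in names if name.name == "SKILL.md"]
    if not instructions:
        raise ValueError("The archive has no SKILL.md.")

    # Assumption: the shallowest SKILL.md marks the skill's root folder.
    root = min(instructions, key=lambda name: len(name.parts)).parent
    incoming = {
        name.relative_to(root).as_posix() for name in names if root in name.parents
    }
    return sorted(installed - incoming)
```

Pass the folder that **Show in** highlights as `skill_folder`. Add any listed file you want to keep to the archive before you upload it.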

## Word, Excel, and PowerPoint files in a skill

In Chat, Claude needs [**Advanced file analysis in Chat**](/docs/government/config/settings#advanced-file-analysis-in-chat) to open Word, Excel, and PowerPoint files in a skill. If Claude says that it can't open one, try again a few minutes later, because part of this feature downloads in the background. If Claude still can't open the file, ask your administrator. Claude reads text files (`.md` or `.txt`) without this feature, so save reference material as text when the layout doesn't matter.
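
To find the files in a skill that depend on this feature, you could list them by extension. This minimal sketch assumes that Word, Excel, and PowerPoint files use the common extensions in `OFFICE_EXTENSIONS`. That set and the `office_files` helper are hypothetical.

```python
from pathlib import Path

# Assumption: these extensions cover the Word, Excel, and PowerPoint files in the skill.
OFFICE_EXTENSIONS = {".doc", ".docx", ".xls", ".xlsx", ".ppt", ".pptx"}


def office_files(skill_folder: Path) -> list:
    """Hypothetical helper: list Office files in the folder and its subfolders."""
    return sorted(
        path.relative_to(skill_folder).as_posix()
        for path in skill_folder.rglob("*")
        # Lowercase the extension so that names such as REPORT.DOCX match.
        if path.is_file() and path.suffix.lower() in OFFICE_EXTENSIONS
    )
```

Each file in the result is a candidate to save as `.md` or `.txt`.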

## Skills for administrators

To distribute a skill to the members you manage, upload it in the admin portal, on its own or in a plugin, as described under [Distribute skills](/docs/government/config/plugins-and-connectors#distribute-skills). Either way, members receive the skill as part of a plugin. To change or retire the skill, [update or remove the plugin](/docs/government/config/plugins-and-connectors#update-or-remove-a-plugin).

[**Let members create skills**](/docs/government/config/settings#let-members-create-skills) controls whether members can create or upload skills of their own.