# Video walkthroughs for Claude Desktop
Source: https://claude.com/docs/government/desktop/video-walkthroughs

Watch short narrated walkthroughs of signing in to Claude Desktop with Claude for Government, bringing your work over, and finding your way around the app.

> **Who this is for:** Anyone using Claude Desktop connected to Claude for Government. If you set up or manage Claude for Government for your agency, see [Video walkthroughs for administrators](/docs/government/video-walkthroughs) instead.

Each video is one to three minutes long and narrated, with on-screen captions.

## End-user series

The videos go in order, from your first sign-in to getting help.

### Signing in for the first time

Signing in to Claude Desktop with your work account and a pairing code, then a first look at the home screen, the model picker, and Code, which is for software work.

Video: Signing in for the first time (1 min 19 s). Narrated with an AI-generated voice, with on-screen captions.

> **Transcript**
>
> Your agency sets up Claude Desktop. You sign in with your work account. No separate Claude account is needed.
>
> Open Claude, and select Sign in with your organization.
>
> Claude shows a pairing code and opens your browser.
>
> In the browser, enter your work email and select Continue. Then sign in the way you always do at your agency.
>
> Next comes the system-use notification. Read it, and acknowledge it.
>
> Check that the code in the browser matches the one in Claude, then select Approve.
>
> Go back to Claude. If it asks you to confirm the account, check that the email address is yours, and select Continue.
>
> If Claude asks what kind of work you do, pick a role and select Continue. If a guided setup starts, follow it or select New in the sidebar. On the home screen, type what you need in the message box. The model picker lists the models your organization gives you.
>
> If your organization gives you Code, use it for software work.
>
> If you can sign in but the model picker is empty, ask your organization's owner to check your access.

### Bringing your chats and projects over from Claude for Government Web

Copying your conversations and projects from Claude for Government Web into Claude Desktop. Read more: [Run the import](/docs/government/desktop/import#run-the-import).

Video: Bringing your chats and projects over from Claude for Government Web (1 min 56 s). Narrated with an AI-generated voice, with on-screen captions.

> **Transcript**
>
> If you used Claude for Government Web, you can copy your chats and projects into Claude Desktop. First, make sure Claude Desktop is up to date. Your work email in Claude Desktop must be the one you used on the web app.
>
> In Claude Desktop, open Settings, then Import and export, and select Import.
>
> Select Sign in to Claude for Government Web, then Sign in. Claude shows a one-time code and opens a tab in your browser.
>
> In that tab, enter the code from Claude and approve the request. If you are asked to sign in, use your work account. Then go back to Claude.
>
> Check that the email shown is yours, then select Fetch export, and wait while Claude downloads your chats and projects.
>
> Select Continue, review what will be added, then select Import. When it finishes, the dialog reports what came over. Select Done.
>
> Your conversations appear in the sidebar, and your projects under Projects. Projects other people shared with you do not come over.
>
> To continue an imported conversation, send a message. The first time in each one, Claude asks you to confirm. Select Trust and resume.
>
> A project that had instructions shows a notice, and Claude won't follow them until you accept them. Select Review instructions to edit and save them, or select Use as is.
>
> The import only copies. If the import fails, try it again. If it keeps failing or something is missing, ask your administrator.

### Chat, Cowork, and Code

Asking questions, attaching files, using projects, working in your folders, and using Code. The first part shows Claude Desktop version 4 or later, and the part from 2:02 covers earlier versions.

Video: Chat, Cowork, and Code (2 min 49 s). Narrated with an AI-generated voice, with on-screen captions.

> **Transcript**
>
> Claude Desktop used to have you choose between Chat, for questions, and Cowork, for work in your folders. In version 4 or later, the home screen has one message box and no choice to make. This video shows version 4 or later first, then earlier versions.
>
> To find your version, open About from the app's menu, and read the number before the first dot.
>
> On the home screen, type what you need in the message box. Your earlier conversations are in the sidebar.
>
> For current information, Claude can search the web, if your organization has turned that on. By default, Claude asks before every search. It shows you the search it wants to run. Select Allow once to run it, or turn it down.
>
> Claude also reads files you attach, such as PDFs and text files. Add one with the plus button and ask for a summary.
>
> Projects keep ongoing work in one place. A project holds your instructions and folders for Claude to read. Open a project and type what you need.
>
> Claude can also work in your folders, though not everyone has this. If you do, select Project or folder under the message box, and add a folder. Claude asks whether it may change files there. Select Allow.
>
> Describe the outcome you want, such as a one-page summary saved in that folder. Claude works through the steps on its own. By default, if it needs another folder, it asks first. When it finishes, the summary is a file in your folder.
>
> If you have Code, select its icon at the top of the sidebar. Code is for software development, and it works directly in the folder you open.
>
> Your organization's settings and your computer decide which of these you have, so a colleague may see something different. If something is missing for you, ask your organization's owner.
>
> Now for versions before version 4. If you see Chat and Cowork, choose one before you type. They are either tabs at the top of the sidebar, next to Code, or a choice in the message box. If you see neither, follow the first part of this video.
>
> Choose Chat for questions, web searches, and attached files. Choose Cowork to work in a folder. If Cowork is a tab, your projects are on that tab. If you can't select Cowork, you don't have it on this computer.
>
> To get the newer home screen, select Check for Updates in the app's menu. If you can't, ask your IT administrator to update the app.
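
The version check in this video comes down to one rule: read the number before the first dot and compare it with 4. Here is a minimal sketch of that rule. The function names and sample versions are hypothetical.

```python
def major_version(version: str) -> int:
    """Return the number before the first dot."""
    return int(version.strip().split(".", 1)[0])


def is_version_4_or_later(version: str) -> bool:
    """Hypothetical helper: True when the first part of the video applies."""
    # Compare as numbers, not text, so that "10.2" counts as later than 4.
    return major_version(version) >= 4


# Hypothetical sample versions.
for sample in ("3.9.2", "4.0.1", "10.2"):
    print(sample, is_version_4_or_later(sample))
# 3.9.2 False
# 4.0.1 True
# 10.2 True
```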

### Connectors, plugins, and skills from your agency

Connecting Microsoft 365, installing plugins your organization offers, and adding a skill, all from **Plugins** in the sidebar. Read more: [Plugins in Claude Desktop](/docs/government/desktop/plugins) and [Skills in Claude Desktop](/docs/government/desktop/skills).

Video: Connectors, plugins, and skills from your agency (1 min 31 s). Narrated with an AI-generated voice, with on-screen captions.

> **Transcript**
>
> Open Plugins in the sidebar for your plugins, connectors, and skills. Earlier versions call it Customize. A connector lets Claude reach another service.
>
> If your organization has set up Microsoft 365, select the button next to it, and sign in with your Microsoft work account. Claude can then search your mail, calendar, and files, and can read your chats in Teams, reaching only what you can already open.
>
> Claude can search Microsoft 365 without asking you first.
>
> A plugin packages skills and commands. The Plugins page lists the ones already installed. Open one to see its skills and switch it on or off.
>
> From the same page, look through what your organization offers, and install the plugins you want.
>
> A skill teaches Claude one task your way, set up once and reused. If your organization allows it, select Add under Skills to write or upload one.
>
> The skill appears in your list. Skills you add stay on this computer.
>
> Ask for something the skill covers, and Claude can load it on its own.
>
> If something you expect is missing, ask your organization's owner.

### Replacing a shared project

Turning a shared project from Claude for Government Web into a skill, then checking, trying, and sharing the skill. Read more: [Replace shared projects](/docs/government/replace-shared-projects).

Video: Replacing a shared project (2 min 30 s). Narrated with an AI-generated voice, with on-screen captions.

> **Transcript**
>
> Claude Desktop connected to Claude for Government has no shared projects. To give your team what a shared project held in the web app, turn its instructions into a skill, and put its reference files in a shared folder. Follow your agency's policies for sharing data.
>
> The person who created the project makes the skill. First, import the project, accept its instructions, and make its files readable. The docs page Replace shared projects has those steps, and the prompt you need next.
>
> Open the project, and paste the prompt in the message box. Attach any files that your teammates added to the project, then send it.
>
> Claude lists the project's steps, rules, and files, and asks you questions. Say what to keep. Don't type passwords or private details.
>
> Claude then writes the skill as a file and suggests test requests. Select the Save button on the file.
>
> Read the skill before you share it. Open Plugins, then Skills. Open the skill, and review its description and all of its instructions. Check that the steps match how your team works, that it holds no passwords or private details, and that your agency's policies allow sharing it.
>
> Next, try it. In a new conversation outside the project, send one of Claude's test requests. Look for the skill's name in the steps of the reply, and expand the steps if they are collapsed. If the name isn't there, make the skill's description more specific, and try again.
>
> To share the skill, open it again. In its menu, select the item that starts with Show in, and copy the skill's folder. Send the skill file from that copy to your teammates, or to an administrator, who can deliver it in a plugin.
>
> Each teammate reads the whole file. Then, under Skills, they select Add, and upload it.
>
> Put the reference files in a OneDrive or SharePoint folder that the whole team can open. With Microsoft 365 connected, Claude can read and search the files that each person can already open.
>
> A skill applies only when a task matches it, or when you select it. If your team needs its instructions in every conversation, each person can keep a copy of the project instead. The docs page shows how.
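
Before you share a skill, you check that it holds no passwords or private details. A pattern search can point you to lines that deserve a second look. This is a minimal sketch, assuming the skill's instructions are plain text. The patterns, the function name, and the sample text are hypothetical and are not part of Claude Desktop.

```python
import re

# Hypothetical patterns: they catch common shapes only, not every private detail.
PATTERNS = {
    "password or key": re.compile(
        r"\b(password|secret|token|api[_ -]?key)\b\s*[:=]\s*\S+", re.IGNORECASE
    ),
    "email address": re.compile(r"\b[\w.+-]+@[\w-]+(?:\.[\w-]+)+\b"),
    "SSN-shaped number": re.compile(r"\b\d{3}-\d{2}-\d{4}\b"),
}


def flag_lines(text: str) -> list[tuple[int, str]]:
    """Return (line number, label) for each pattern that matches a line."""
    findings = []
    for number, line in enumerate(text.splitlines(), start=1):
        for label, pattern in PATTERNS.items():
            if pattern.search(line):
                findings.append((number, label))
    return findings


# Hypothetical skill text.
sample = (
    "Summarize the weekly report.\n"
    "password: hunter2\n"
    "Send questions to jane.doe@example.com\n"
)
print(flag_lines(sample))
# [(2, 'password or key'), (3, 'email address')]
```

An empty result means only that these patterns found nothing, so you still read the whole skill yourself.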

### Your account, usage limits, and getting help

The **Account**, **Usage**, and **Sessions** pages, signing in again after an idle timeout, the [diagnostic report](/docs/government/account/overview#make-a-diagnostic-report), and whom to ask about access or the app. Read more: [Your account](/docs/government/account/overview).

Video: Your account, usage limits, and getting help (1 min 16 s). Narrated with an AI-generated voice, with on-screen captions.

> **Transcript**
>
> Your account pages are in the web portal. In a browser, open your agency's Claude for Government address followed by /gateway, and sign in. Account shows who you are and what access you have.
>
> Usage shows how much of your allowance you have used, and when it resets. If a limit fills, your access pauses until it resets.
>
> Sessions lists every place you are signed in. To sign one out, select Sign out on its row.
>
> In the app, your session ends after a period of inactivity that your agency sets. Claude Desktop then asks you to sign in again.
>
> Select the Sign in again button. Your browser opens. Finish signing in there, and the app reconnects. Your chats stay on your computer.
>
> If something isn't working, your help desk may ask for a diagnostic report. In Claude Desktop, you make one from the Help menu, under Troubleshooting.
>
> Export it to a file, then review it before you attach it to your ticket, so you know what you are sharing.
>
> Ask your organization's owner about your access or allowance, and your IT help desk about the app.
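
The web portal address is your agency's Claude for Government address followed by `/gateway`. This minimal sketch shows how the two parts join. The address `https://claude.agency.example` and the function name are hypothetical, so use the address your agency gave you.

```python
def portal_url(agency_address: str) -> str:
    """Append /gateway to the agency's Claude for Government address."""
    # Drop any trailing slash first so the result has no double slash.
    return agency_address.rstrip("/") + "/gateway"


# Hypothetical address: replace it with your agency's own.
print(portal_url("https://claude.agency.example/"))
# https://claude.agency.example/gateway
```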

## Optional features

This video covers a feature that your administrator can turn on.

### Move to a new computer

Exporting your Claude Desktop data to a zip file on your old computer and importing it on your new one, plus what the move carries over and when to use the Web import as well. Read more: [Move your data to another computer](/docs/government/desktop/import#move-your-data-to-another-computer).

Video: Move to a new computer (2 min 38 s). Narrated with an AI-generated voice, with on-screen captions.

> **Transcript**
>
> If your organization allows it, you can move your Claude Desktop data to a new computer. Both computers need an up-to-date Claude Desktop and the same operating system. On your old computer, open the account menu, then select Settings.
>
> Open the Import and export page. If it has no Export button, update Claude Desktop, then ask your administrator. Select Export, then Export again in the dialog, and choose where to save the zip file. If the export skipped anything, the last screen lists it. The zip file is not encrypted, so keep it private.
>
> Copy the zip file to your new computer, in a way that your organization allows. If you use Code, also copy the folders you work in to the same place on the new computer. Open each one in Code and select Trust workspace. Then, in Settings, under Import and export, select Import, then Choose file.
>
> Pick the zip file, select Continue, then select Import. Claude Desktop asks whether the file is your own export. If you made the file yourself, select Import as my own.
>
> When the import finishes, the dialog reports what came over. Select Done.
>
> Your chats appear in the sidebar, and your projects under Projects.
>
> When you choose Import as my own, your conversations come along, with their files and Claude's memory. If your organization allows them, skills you saved, plugins you uploaded, and scheduled tasks come along, turned off.
>
> Claude won't follow imported project instructions until you accept them.
>
> Some data stays behind, such as sign-ins, connectors, and folders you added to a project or task.
>
> Why not just import from Claude for Government Web? That import brings only what was in the web app, not your work in Claude Desktop.
>
> If you ran the Web import on your old computer, the zip file also carries the chats and projects from the web app.
>
> You can use both imports. If the Web import already ran on the new computer, Claude Desktop lists the projects that are in both. Select Merge into existing, so each project appears once.
>
> To continue an imported chat, send your message. The first time in each one, Claude asks you to confirm. Select Trust and resume to continue.
>
> This is a copy, not a sync. Your data stays on the old computer, so keep that computer until you finish the move.
>
> Delete every copy of the zip file when you no longer need it.
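
The move depends on the zip file arriving intact. One optional way to confirm that is to test the archive and compare its SHA-256 checksum on both computers. This check is not part of the Claude Desktop steps. It is a minimal sketch, assuming the export is a standard zip file and Python is available on both computers. The function names and the file name `claude-export.zip` are hypothetical.

```python
import hashlib
import zipfile


def sha256_of(path: str) -> str:
    """Return the SHA-256 checksum of a file as hexadecimal text."""
    digest = hashlib.sha256()
    with open(path, "rb") as handle:
        # Read 1 MiB at a time so a large export does not fill memory.
        for chunk in iter(lambda: handle.read(1024 * 1024), b""):
            digest.update(chunk)
    return digest.hexdigest()


def check_export(path: str) -> tuple[str, int]:
    """Return the checksum and entry count, or raise if an entry is damaged."""
    # Assumption: the export is a standard zip file.
    with zipfile.ZipFile(path) as archive:
        # testzip() returns the name of the first damaged entry, or None.
        damaged = archive.testzip()
        if damaged is not None:
            raise ValueError(f"Damaged entry: {damaged}")
        entry_count = len(archive.namelist())
    return sha256_of(path), entry_count


# Hypothetical file name: use the name you chose when you saved the export.
# print(check_export("claude-export.zip"))
```

Run the check on the old computer and again on the new one. Matching checksums indicate that the copy is the same file. The check only reads the zip file and does not encrypt it.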